# Claude Agent SDK Demos

> ⚠️ **IMPORTANT**: These are demo applications by Anthropic. They are intended for local development only and should NOT be deployed to production or used at scale.

This repository collects demos of the [Claude Agent SDK](https://platform.claude.com/docs/en/agent-sdk/overview), each showing a different way to build an AI-powered application with Claude.

## Available Demos

### 📧 [Email Agent](./email-agent)
An in-development IMAP email assistant that can:
- Display your inbox
- Perform agentic search to find emails
- Provide AI-powered email assistance

### 📊 [Excel Demo](./excel-demo)
Examples of using Claude to work with spreadsheets and Excel files.

### 👋 [Hello World](./hello-world)
A simple getting-started example that covers the basics of the Claude Agent SDK.

### 🔄 [Hello World V2](./hello-world-v2)
Examples for the V2 Session API (`unstable_v2_*`): separate `send()`/`stream()` instead of a single `query()` generator, with multi-turn conversation and session persistence patterns.
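
A minimal sketch of the `send()`/`stream()` split, to show why it suits multi-turn conversations. `EchoSession` and `runTurn` are hypothetical in-memory stand-ins rather than SDK code, and the real `unstable_v2_*` signatures and message types may differ.

```typescript
// Hypothetical stand-in for a V2-style session; not the SDK's implementation.
class EchoSession {
  private transcript: string[] = [];
  private pending: string | undefined;

  // send() only records the user's turn; it produces no output itself.
  async send(message: string): Promise<void> {
    this.pending = message;
  }

  // stream() yields the reply to the latest send(), one chunk at a time.
  async *stream(): AsyncGenerator<string> {
    if (this.pending === undefined) return;
    this.transcript.push(this.pending);
    this.pending = undefined;
    yield `turn ${this.transcript.length}: `;
    yield this.transcript.join(" | "); // echoes every turn seen so far
  }
}

// Hypothetical helper: one send() followed by draining stream().
async function runTurn(session: EchoSession, message: string): Promise<string> {
  await session.send(message);
  let reply = "";
  for await (const chunk of session.stream()) reply += chunk;
  return reply;
}

async function demoSession(): Promise<string[]> {
  const session = new EchoSession();
  const first = await runTurn(session, "hello");
  const second = await runTurn(session, "again"); // same session, so history carries over
  return [first, second];
}

demoSession().then((replies) => console.log(replies));
```

Because the session object outlives each turn, the caller can run its own logic between one `stream()` and the next `send()`.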

### 🔬 [Research Agent](./research-agent)
A multi-agent system that coordinates specialized subagents to research a topic and generate a comprehensive report:
- Breaks research requests into subtopics
- Spawns parallel researcher agents to search the web
- Synthesizes findings into detailed reports
- Tracks subagent activity in detail
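
The steps above can be sketched as a fan-out/fan-in pipeline. This is a rough illustration, not the demo's code: `splitRequest`, `Researcher`, and `runResearch` are hypothetical names, a comma split stands in for model-driven decomposition, and concatenation stands in for synthesis.

```typescript
// Hypothetical type: in the demo this role is played by a web-searching subagent.
type Researcher = (subtopic: string) => Promise<string>;

// Assumption: a comma split stands in for model-driven topic decomposition.
function splitRequest(request: string): string[] {
  return request
    .split(",")
    .map((part) => part.trim())
    .filter((part) => part.length > 0);
}

// Hypothetical coordinator: fan out, record activity, then combine the results.
async function runResearch(
  request: string,
  researcher: Researcher,
  activityLog: string[],
): Promise<string> {
  const findings = await Promise.all(
    splitRequest(request).map(async (subtopic) => {
      activityLog.push(`start ${subtopic}`);
      const notes = await researcher(subtopic);
      activityLog.push(`done ${subtopic}`);
      return { subtopic, notes };
    }),
  );
  // Assumption: joining sections stands in for model-driven synthesis.
  return findings.map((f) => `## ${f.subtopic}\n${f.notes}`).join("\n\n");
}

// Stub researcher that returns placeholder notes instead of searching the web.
const stubResearcher: Researcher = async (subtopic) => `notes on ${subtopic}`;

runResearch("pricing, competitors", stubResearcher, []).then((text) => console.log(text));
```

`Promise.all` starts every researcher before waiting on any of them and returns results in subtopic order, so the report layout does not depend on which researcher finishes first.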

### 🎨 [AskUserQuestion Previews](./ask-user-question-previews)
A branding assistant that renders `AskUserQuestion` options as visual HTML preview cards instead of plain text labels:
- Opts in to `previewFormat: "html"` so each option includes a styled HTML mockup
- Round-trips questions from the SDK's `canUseTool` callback to a browser over WebSocket
- Uses plan mode to steer Claude toward asking clarifying questions before it acts
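
One plausible way to build that round trip is to keep a promise pending until the browser answers. In this sketch, `QuestionBridge` and the frame fields (`id`, `question`, `options`, `answer`) are hypothetical, and a plain function call stands in for the WebSocket.

```typescript
// Option shape; `preview` holds the option's HTML fragment.
interface PreviewOption {
  label: string;
  preview: string;
}

// Hypothetical helper that matches browser answers to outstanding questions by id.
class QuestionBridge {
  private nextId = 1;
  private waiting = new Map<number, (answer: string) => void>();
  private sendToBrowser: (frame: string) => void;

  constructor(sendToBrowser: (frame: string) => void) {
    this.sendToBrowser = sendToBrowser;
  }

  // A permission callback could await this; it resolves once the browser replies.
  ask(question: string, options: PreviewOption[]): Promise<string> {
    const id = this.nextId++;
    return new Promise<string>((resolve) => {
      this.waiting.set(id, resolve);
      this.sendToBrowser(JSON.stringify({ id, question, options }));
    });
  }

  // Call this for each incoming frame; frames with unknown ids are ignored.
  onBrowserMessage(frame: string): void {
    const { id, answer } = JSON.parse(frame) as { id: number; answer: string };
    const resolve = this.waiting.get(id);
    if (!resolve) return;
    this.waiting.delete(id);
    resolve(answer);
  }
}

// Fake browser that always picks the first card.
const bridge: QuestionBridge = new QuestionBridge((frame) => {
  const { id, options } = JSON.parse(frame) as { id: number; options: PreviewOption[] };
  bridge.onBrowserMessage(JSON.stringify({ id, answer: options[0].label }));
});

bridge
  .ask("Which palette?", [{ label: "Warm", preview: "<div>Warm</div>" }])
  .then((answer) => console.log(answer));
```

Keying on an id lets several questions be outstanding at once without mixing up their answers.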

### 💬 [Simple Chat App](./simple-chatapp)
A React + Express chat UI backed by the SDK, showing a full conversation loop over WebSocket with streaming responses.
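
A small sketch of how a streamed reply might travel from server to UI, assuming a hypothetical two-frame protocol (`chunk` and `done`). `relayReply` and `applyFrame` are illustrative names, and the demo's actual message format may differ.

```typescript
// Hypothetical wire format; not the demo's actual protocol.
type ChatFrame = { type: "chunk"; text: string } | { type: "done" };

interface ReplyState {
  text: string;
  complete: boolean;
}

// Server side: forward each chunk as it arrives, then mark the end of the reply.
async function relayReply(
  chunks: AsyncIterable<string>,
  send: (frame: string) => void,
): Promise<void> {
  for await (const text of chunks) send(JSON.stringify({ type: "chunk", text }));
  send(JSON.stringify({ type: "done" }));
}

// Client side: a pure reducer that folds each frame into a new state object.
function applyFrame(state: ReplyState, raw: string): ReplyState {
  const frame = JSON.parse(raw) as ChatFrame;
  return frame.type === "chunk"
    ? { ...state, text: state.text + frame.text }
    : { ...state, complete: true };
}

// Stub generator standing in for streamed model output.
async function* fakeModel(): AsyncGenerator<string> {
  yield "Hello, ";
  yield "world";
}

async function demoChat(): Promise<ReplyState> {
  let state: ReplyState = { text: "", complete: false };
  await relayReply(fakeModel(), (frame) => {
    state = applyFrame(state, frame); // direct call in place of a WebSocket hop
  });
  return state;
}

demoChat().then((state) => console.log(state));
```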

### 📄 [Resume Generator](./resume-generator)
Generates a one-page `.docx` resume by web-searching a person's name (LinkedIn, GitHub, news) and assembling the findings.

## Quick Start

Each demo lives in its own directory. Open the one you want and follow its README for setup and usage details.

## Prerequisites

- [Bun](https://bun.sh) runtime (or Node.js 18+)
- An Anthropic API key ([get one here](https://console.anthropic.com))
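
These requirements can be checked before running a demo. The sketch below uses a hypothetical `checkPrerequisites` helper and assumes the key is supplied through an `ANTHROPIC_API_KEY` environment variable; check each demo's README for how it actually loads the key.

```typescript
type StringMap = Record<string, string | undefined>;

// Hypothetical helper: returns one message per unmet prerequisite.
function checkPrerequisites(versions: StringMap, env: StringMap): string[] {
  const problems: string[] = [];

  // Either Bun or Node.js 18+ satisfies the runtime requirement.
  const nodeMajor = Number.parseInt(versions.node ?? "0", 10);
  if (!versions.bun && nodeMajor < 18) {
    problems.push("Install Bun or Node.js 18+");
  }

  // Assumption: the demo reads its key from ANTHROPIC_API_KEY.
  if (!env.ANTHROPIC_API_KEY) {
    problems.push("Set ANTHROPIC_API_KEY");
  }
  return problems;
}

// Sample input: a supported Node.js version but no key.
console.log(checkPrerequisites({ node: "18.0.0" }, {}));
```

To check the current machine, call `checkPrerequisites(process.versions, process.env)`.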

## Getting Started

1. **Clone the repository**
   ```bash
   git clone https://github.com/anthropics/claude-agent-sdk-demos.git
   cd claude-agent-sdk-demos
   ```

2. **Choose a demo and navigate to its directory**
   ```bash
   cd email-agent  # or any other demo directory, e.g. excel-demo or hello-world
   ```

3. **Follow the demo-specific README** for setup and usage instructions

## Resources

- [Claude Agent SDK Documentation](https://platform.claude.com/docs/en/agent-sdk)
- [API Reference](https://platform.claude.com/docs/en/agent-sdk/api-reference)
- [GitHub Issues](https://github.com/anthropics/claude-agent-sdk-demos/issues)

## Support

These are demo applications provided as-is. For issues related to:
- **Claude Agent SDK**: [SDK Documentation](https://platform.claude.com/docs/en/agent-sdk)
- **Demo Issues**: [GitHub Issues](https://github.com/anthropics/sdk-demos/issues)
- **API Questions**: [Anthropic Support](https://support.anthropic.com)

## License

MIT. This is sample code for demonstration purposes.
